# Linear GraphQL API — Reference

Single endpoint: `POST https://api.linear.app/graphql`. Headers:

```
Authorization: ${LINEAR_API_KEY}       # personal API key — NO "Bearer" prefix
Content-Type: application/json
```

(OAuth2 tokens use `Authorization: Bearer <token>` instead.)
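
A minimal sketch of how the two header styles could be applied with only the standard library. The
helper names `build_request` and `send` are hypothetical, and the `{query, variables}` body is the
usual GraphQL-over-HTTP shape.

```python
import json
import urllib.request

ENDPOINT = "https://api.linear.app/graphql"


def build_request(query, variables=None, *, token, oauth=False):
    """Hypothetical helper: build (but do not send) a GraphQL POST request."""
    # Personal API keys are sent bare; OAuth2 tokens take the "Bearer" prefix.
    auth = f"Bearer {token}" if oauth else token
    body = json.dumps({"query": query, "variables": variables or {}}).encode("utf-8")
    return urllib.request.Request(
        ENDPOINT,
        data=body,
        method="POST",
        headers={"Authorization": auth, "Content-Type": "application/json"},
    )


def send(request):
    """Hypothetical helper: send the request and decode the JSON response."""
    with urllib.request.urlopen(request) as response:
        return json.load(response)
```

For example, `send(build_request("{ viewer { id name } }", token=api_key))` with `api_key` read from
`LINEAR_API_KEY`.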

Official docs: `https://linear.app/developers`. Schema reference:
`https://studio.apollographql.com/public/Linear-API/variant/current/schema/reference`.

## Table of contents

- [Query grammar](#query-grammar)
- [Filter operators](#filter-operators)
- [Issues](#issues)
- [Comments & reactions](#comments--reactions)
- [Teams & workflow states](#teams--workflow-states)
- [Projects & milestones](#projects--milestones)
- [Cycles](#cycles)
- [Labels](#labels)
- [Users & organization](#users--organization)
- [Documents & project updates](#documents--project-updates)
- [Attachments](#attachments)
- [Notifications & favorites](#notifications--favorites)
- [Webhooks](#webhooks)
- [Schema introspection](#schema-introspection)
- [Cross-cutting notes](#cross-cutting-notes)

---

## Query grammar

All list fields are **connections**: they take `first`/`after` (or `last`/`before`), `orderBy`, and
`filter`, and return `{ nodes [...], pageInfo { hasNextPage endCursor } }`.

```graphql
issues(
  first: 50              # page size, max 250
  after: "cursor"        # from pageInfo.endCursor
  orderBy: updatedAt     # createdAt | updatedAt
  filter: { ... }        # see Filter operators
  includeArchived: false
) { nodes { ... } pageInfo { hasNextPage endCursor } }
```

Connections expose only `edges`, `nodes`, and `pageInfo` — there is **no `totalCount`** on any
Linear connection type. To count, paginate and count `nodes`. Exception: the search payloads
(`searchIssues`, `searchProjects`, `searchDocuments`) do return `totalCount`.
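
Counting by pagination can be sketched as follows. `execute(query, variables)` is a hypothetical
callable that posts to the endpoint and returns the response's `data` object; the `IssueFilter`
type name is an assumption worth confirming through introspection.

```python
# Assumption: the filter argument's input type is named IssueFilter.
COUNT_QUERY = """
query ($after: String, $filter: IssueFilter) {
  issues(first: 250, after: $after, filter: $filter) {
    nodes { id }
    pageInfo { hasNextPage endCursor }
  }
}
"""


def count_issues(execute, issue_filter=None):
    """Hypothetical helper: walk every page and sum the node counts."""
    total, cursor = 0, None
    while True:
        page = execute(COUNT_QUERY, {"after": cursor, "filter": issue_filter})["issues"]
        total += len(page["nodes"])
        if not page["pageInfo"]["hasNextPage"]:
            return total
        # Feed this page's endCursor into the next request's `after`.
        cursor = page["pageInfo"]["endCursor"]
```

Selecting only `id` at the maximum page size keeps both the payload and the number of round trips
small.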

Mutations take an `input` object and return `{ success, lastSyncId, <object> }`. Always check
`success`.
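
One possible way to enforce the `success` check is a small wrapper over the decoded response. The
names `MutationError` and `unwrap_mutation` are hypothetical; the top-level `errors` array is the
standard GraphQL error shape.

```python
class MutationError(RuntimeError):
    """Hypothetical error type for failed mutations."""


def unwrap_mutation(response, name):
    """Return the payload of mutation `name`, or raise if it did not succeed."""
    # Standard GraphQL errors appear next to (or instead of) `data`.
    if response.get("errors"):
        messages = "; ".join(err["message"] for err in response["errors"])
        raise MutationError(f"{name}: {messages}")
    payload = (response.get("data") or {}).get(name)
    # Treat a missing payload the same as success: false.
    if not payload or not payload.get("success"):
        raise MutationError(f"{name}: success was not true")
    return payload
```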

## Filter operators

Comparators wrap each field: `{ field: { op: value } }`.

- **`eq` / `neq`** (all) — `{ priority: { eq: 1 } }`
- **`in` / `nin`** (all) — `{ state: { type: { nin: ["completed","canceled"] } } }`
- **`lt` / `lte` / `gt` / `gte`** (number, date) — `{ createdAt: { gt: "2025-01-01" } }`
- **`contains` / `notContains`** (string) — `{ title: { contains: "crash" } }`
- **`containsIgnoreCase`** (string) — `{ title: { containsIgnoreCase: "Crash" } }`
- **`startsWith` / `endsWith`** (string) — `{ title: { startsWith: "Crash" } }`
- **`null`** (all) — `{ assignee: { null: true } }`, unassigned

Relation filters nest: `{ team: { key: { eq: "ENG" } } }`,
`{ assignee: { email: { eq: "a@b.c" } } }`.

Boolean logic: `{ and: [ {...}, {...} ] }`, `{ or: [ {...}, {...} ] }`. Top-level fields in one
filter object are implicitly AND'd.

Collection filters (on has-many relations): `{ labels: { some: { name: { eq: "bug" } } } }`,
`{ labels: { every: {...} } }`, `{ labels: { length: { eq: 0 } } }`.
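
A sketch combining relation, collection, and boolean filters into one object: open bugs on a team
that are either unassigned or assigned to one person. The function name and its parameters are
hypothetical; the operators come from the lists above.

```python
import json


def open_bugs_filter(team_key, email):
    """Hypothetical helper: build a filter to pass as a GraphQL variable."""
    return {
        # Top-level keys are implicitly AND'd together.
        "team": {"key": {"eq": team_key}},
        "state": {"type": {"nin": ["completed", "canceled"]}},
        "labels": {"some": {"name": {"eq": "bug"}}},
        # Either branch may match: unassigned, or assigned to `email`.
        "or": [
            {"assignee": {"null": True}},
            {"assignee": {"email": {"eq": email}}},
        ],
    }


# Serializing as a variable leaves quoting and escaping to the JSON encoder.
variables_json = json.dumps({"filter": open_bugs_filter("ENG", "a@b.c")})
```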

## Issues

### Reads

- **`issue(id: "ENG-123")`** — Fetch one by UUID or human identifier.
- **`issues(filter, orderBy, first, after)`** — Workspace-wide list.
- **`searchIssues(term, first, after, filter, includeComments)`** — Full-text search.
- **`issueSearch(query, first, after)`** — Older search field, same idea.
- **`viewer { assignedIssues(...) createdIssues(...) }`** — Your issues.
- **`team(id) { issues(...) }`** — Per-team.
- **`project(id) { issues(...) }`** — Per-project.
- **`cycle(id) { issues(...) }`** — Per-cycle.

Key `Issue` fields: `id`, `identifier`, `number`, `title`, `description` (Markdown),
`descriptionState` (ProseMirror), `url`, `branchName` (suggested git branch), `priority` (0–4),
`priorityLabel`, `estimate`, `sortOrder`, `dueDate`, `slaStartedAt`, `createdAt`, `updatedAt`,
`completedAt`, `canceledAt`, `archivedAt`, `triagedAt`, `snoozedUntilAt`,
`state { id name type color position }`, `assignee`, `creator`, `subscribers`, `team`, `project`,
`projectMilestone`, `cycle`, `parent`, `children`, `labels`, `comments`, `attachments`, `relations`
(blocks / blockedBy / related / duplicate), `history`.

### Mutations

- **`issueCreate(input)`** — `teamId` (required), `title` (required), `description`, `priority`, `stateId`, `assigneeId`, `labelIds`, `projectId`, `cycleId`, `parentId`, `estimate`, `dueDate`, `subscriberIds`, `sortOrder`.
- **`issueUpdate(id, input)`** — Any subset of the above.
- **`issueDelete(id)`** — Soft delete (moves to trash).
- **`issueArchive(id)` / `issueUnarchive(id)`** — Archive / restore.
- **`issueBatchCreate(input: {issues: [...]})`** — Bulk create.
- **`issueBatchUpdate(ids, input)`** — Bulk update.
- **`issueAddLabel(id, labelId)` / `issueRemoveLabel(id, labelId)`** — Toggle one label.
- **`issueRelationCreate(input: {issueId, relatedIssueId, type})`** — `type` ∈ `blocks`, `duplicate`, `related`, `similar`.
- **`issueSubscribe(id, userId)` / `issueUnsubscribe(id, userId)`** — Subscriptions.
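
A minimal `issueCreate` sketch. `execute(query, variables)` is a hypothetical callable returning the
response's `data` object, `create_issue` is a hypothetical helper, and the `IssueCreateInput` type
name is an assumption.

```python
# Assumption: the input type is named IssueCreateInput.
ISSUE_CREATE = """
mutation ($input: IssueCreateInput!) {
  issueCreate(input: $input) { success issue { id identifier url } }
}
"""


def create_issue(execute, team_id, title, **optional):
    """Hypothetical helper: create an issue and return its id, identifier, and url."""
    issue_input = {"teamId": team_id, "title": title}
    # Drop only None values, so falsy but valid values such as priority=0 are kept.
    issue_input.update({k: v for k, v in optional.items() if v is not None})
    payload = execute(ISSUE_CREATE, {"input": issue_input})["issueCreate"]
    if not payload["success"]:
        raise RuntimeError("issueCreate failed")
    return payload["issue"]
```

Optional keys use the API's own spelling, e.g.
`create_issue(execute, team_uuid, "Crash on login", priority=1, labelIds=[label_uuid])`.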

To move an issue to a state ("In Progress", "Done"), call `issueUpdate` with `stateId` set to the
workflow state's UUID. States belong to a team, so look the UUID up via
`team { states { nodes { id name type } } }`.
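
The lookup-then-update sequence might look like this. `execute(query, variables)` is a hypothetical
callable returning the response's `data` object, `move_issue` is a hypothetical helper, and typing
IDs as `String!` is an assumption.

```python
# Assumption: ID arguments are typed as String in the schema.
STATES_QUERY = """
query ($id: String!) {
  issue(id: $id) { id team { states { nodes { id name type } } } }
}
"""

SET_STATE = """
mutation ($id: String!, $stateId: String!) {
  issueUpdate(id: $id, input: { stateId: $stateId }) { success }
}
"""


def move_issue(execute, issue_ref, state_name):
    """Hypothetical helper: move an issue to the state with the given name."""
    # One read yields both the issue UUID and its team's workflow states.
    issue = execute(STATES_QUERY, {"id": issue_ref})["issue"]
    states = {s["name"]: s["id"] for s in issue["team"]["states"]["nodes"]}
    if state_name not in states:
        raise ValueError(f"no state named {state_name!r}; have {sorted(states)}")
    result = execute(SET_STATE, {"id": issue["id"], "stateId": states[state_name]})
    return result["issueUpdate"]["success"]
```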

## Comments & reactions

- **`comment(id)`** — One comment.
- **`issue(id) { comments(first:) { nodes { id body user createdAt reactions } } }`** — Issue comments.
- **`commentCreate(input: {issueId, body, parentId})`** — `body` is Markdown. `parentId` for threaded replies.
- **`commentUpdate(id, input: {body})`** — Edit.
- **`commentDelete(id)`** — Delete.
- **`reactionCreate(input: {commentId | issueId | projectUpdateId, emoji})`** — Add 👍 etc. `emoji` is the shortcode (`"+1"`).
- **`reactionDelete(id)`** — Remove.
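
A sketch showing that a threaded reply is an ordinary `commentCreate` call with `parentId` added.
`execute(query, variables)` is a hypothetical callable returning the response's `data` object,
`add_comment` is a hypothetical helper, and the `CommentCreateInput` type name is an assumption.

```python
# Assumption: the input type is named CommentCreateInput.
COMMENT_CREATE = """
mutation ($input: CommentCreateInput!) {
  commentCreate(input: $input) { success comment { id } }
}
"""


def add_comment(execute, issue_uuid, body, parent_id=None):
    """Hypothetical helper: post a Markdown comment and return its id."""
    comment_input = {"issueId": issue_uuid, "body": body}
    # Setting parentId nests the comment under an existing one.
    if parent_id is not None:
        comment_input["parentId"] = parent_id
    payload = execute(COMMENT_CREATE, {"input": comment_input})["commentCreate"]
    if not payload["success"]:
        raise RuntimeError("commentCreate failed")
    return payload["comment"]["id"]
```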

## Teams & workflow states

- **`teams(filter, first)`** — List teams.
- **`team(id)`** — By UUID **or key** (`team(id: "ENG")` works).
- **`team { id key name description icon color visibility cyclesEnabled defaultIssueState triageEnabled }`** — Settings. (`private` is deprecated — use `visibility`.)
- **`team { states { nodes { id name type color position } } }`** — Workflow states. `type` ∈ `backlog`, `unstarted`, `started`, `completed`, `canceled`, `triage`, `duplicate`.
- **`team { members { nodes } memberships { nodes } }`** — Team membership.
- **`team { labels { nodes } }`** — Team-scoped labels.
- **`team { activeCycle cycles(filter, first) }`** — Cycle accessors (`currentCycle` / `previousCycle` do not exist).
- **`teamCreate(input)` / `teamUpdate(id, input)` / `teamDelete(id)`** — Manage teams.
- **`workflowStateCreate(input: {teamId, name, type, color, position})`** — New state.
- **`workflowStateUpdate(id, input)` / `workflowStateArchive(id)`** — Manage states.
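
State names can be edited per team while `type` comes from a fixed set, so matching on `type` may be
more portable. A sketch over the `states.nodes` list; `first_state_of_type` is hypothetical, and
it returns the first match in the list.

```python
def first_state_of_type(states, state_type):
    """Hypothetical helper: pick a state from team { states { nodes } } by its type."""
    matches = [s for s in states if s["type"] == state_type]
    if not matches:
        return None
    return matches[0]
```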

## Projects & milestones

- **`projects(filter, first)`** — List. `ProjectFilter` supports `status`, `health`, `lead`, `members`, `accessibleTeams`, date fields.
- **`project(id)`** — One project.
- **`project { id name description status { name type } health progress startDate targetDate completedAt url color icon lead members teams issues projectMilestones projectUpdates documents }`** — Key fields. `status.type` ∈ `backlog`, `planned`, `started`, `paused`, `completed`, `canceled`. `health` ∈ `onTrack`, `atRisk`, `offTrack`. The old string `state` field is deprecated on the `Project` type — use `status`.
- **`projectCreate(input: {name, teamIds, description, statusId, leadId, memberIds, startDate, targetDate})`** — Create.
- **`projectUpdate(id, input)`** — Update.
- **`projectDelete(id)` / `projectUnarchive(id)`** — Trash / restore (`projectArchive` is deprecated — use `projectDelete`).
- **`projectMilestone(id)` / `project { projectMilestones }`** — Milestones.
- **`projectMilestoneCreate(input: {projectId, name, targetDate})`** — Create milestone.

## Cycles

- **`cycles(filter, first)`** — List.
- **`cycle(id)`** — One cycle.
- **`cycle { id number name startsAt endsAt completedAt progress scopeHistory completedScopeHistory issueCountHistory issues uncompletedIssuesUponClose }`** — Key fields.
- **`team { activeCycle }`** — The running cycle.
- **`cycleCreate(input: {teamId, startsAt, endsAt, name})`** — Create (usually auto-created).
- **`cycleUpdate(id, input)`** — Rename, edit dates.

## Labels

- **`issueLabels(filter, first)`** — Workspace labels (team-scoped if `team` filter given).
- **`issueLabel(id)`** — One.
- **`issueLabelCreate(input: {name, color, teamId, parentId, description})`** — `teamId` null = workspace label. `parentId` for label groups.
- **`issueLabelUpdate(id, input)` / `issueLabelDelete(id)`** — Manage.

## Users & organization

- **`viewer`** — The authenticated user. Fields: `id`, `name`, `displayName`, `email`, `avatarUrl`, `active`, `admin`, `isMe`, `teams`, `assignedIssues`, `createdIssues`, `teamMemberships`.
- **`users(filter, first, includeDisabled)`** — Workspace members.
- **`user(id)`** — One user.
- **`organization`** — Workspace. Fields: `id`, `name`, `urlKey`, `logoUrl`, `subscription`, `userCount`, `createdIssueCount`, `periodUploadVolume`, `teams`, `users`, `labels`, `templates`, `integrations`.
- **`userSettings`** — Your preferences, notification settings, etc.

## Documents & project updates

- **`documents(filter, first)` / `document(id)`** — Project/team docs. `content` is Markdown.
- **`documentCreate(input: {title, content, projectId | issueId})`** — Create.
- **`documentUpdate(id, input)` / `documentDelete(id)`** — Manage.
- **`projectUpdates(filter)` / `projectUpdate(id)`** — Status-update posts. Fields: `body`, `health`, `user`, `project`, `createdAt`.
- **`projectUpdateCreate(input: {projectId, body, health})`** — Post an update.
- **`initiatives(filter)` / `initiative(id)`** — Cross-project groupings.
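
A sketch of posting a status update with a client-side check on `health`. It assumes updates accept
the same `health` values listed for projects and that the input type is named
`ProjectUpdateCreateInput`; `execute(query, variables)` and `post_project_update` are hypothetical.

```python
# Assumption: project updates use the same health values as projects.
HEALTH_VALUES = {"onTrack", "atRisk", "offTrack"}

# Assumption: the input type is named ProjectUpdateCreateInput.
POST_UPDATE = """
mutation ($input: ProjectUpdateCreateInput!) {
  projectUpdateCreate(input: $input) { success }
}
"""


def post_project_update(execute, project_uuid, body, health):
    """Hypothetical helper: post a Markdown status update to a project."""
    # Fail locally on a typo instead of spending a round trip.
    if health not in HEALTH_VALUES:
        raise ValueError(f"health must be one of {sorted(HEALTH_VALUES)}")
    update_input = {"projectId": project_uuid, "body": body, "health": health}
    return execute(POST_UPDATE, {"input": update_input})["projectUpdateCreate"]["success"]
```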

## Attachments

- **`attachment(id)` / `attachmentsForURL(url)`** — Look up.
- **`issue(id) { attachments { nodes { id title subtitle url metadata sourceType } } }`** — On an issue.
- **`attachmentCreate(input: {issueId, title, subtitle, url, iconUrl, metadata})`** — Link an external URL (a PR, a doc, a ticket). `url` is unique per issue — creating twice updates.
- **`attachmentLinkURL(issueId, url, title)`** — Shorthand for the above.
- **`attachmentLinkGitHubPR(issueId, url)`** — Typed link for GitHub PRs. Also `attachmentLinkGitLabMR`, `attachmentLinkSlack`, `attachmentLinkZendesk`, etc.
- **`attachmentDelete(id)`** — Remove.
- **`fileUpload(contentType, filename, size)`** — Get a pre-signed upload URL for binary attachments. Returns `{ uploadFile { uploadUrl assetUrl headers } }` — PUT the bytes to `uploadUrl`, then reference `assetUrl`.
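
The two-step `fileUpload` flow can be sketched as below. `execute(query, variables)` and
`prepare_upload` are hypothetical; the argument types and the `headers { key value }` shape are
assumptions to confirm against the schema.

```python
import urllib.request

# Assumptions: argument types as written, and `headers` is a list of key/value pairs.
FILE_UPLOAD = """
mutation ($contentType: String!, $filename: String!, $size: Int!) {
  fileUpload(contentType: $contentType, filename: $filename, size: $size) {
    success
    uploadFile { uploadUrl assetUrl headers { key value } }
  }
}
"""


def prepare_upload(execute, filename, content_type, data):
    """Hypothetical helper: return (PUT request, asset URL) for the given bytes."""
    variables = {"contentType": content_type, "filename": filename, "size": len(data)}
    payload = execute(FILE_UPLOAD, variables)["fileUpload"]
    if not payload["success"]:
        raise RuntimeError("fileUpload failed")
    target = payload["uploadFile"]
    # Copy the returned headers onto the PUT to the pre-signed URL.
    headers = {"Content-Type": content_type}
    headers.update({h["key"]: h["value"] for h in target["headers"]})
    request = urllib.request.Request(
        target["uploadUrl"], data=data, headers=headers, method="PUT"
    )
    return request, target["assetUrl"]
```

Send the request with `urllib.request.urlopen(request)`, then use the returned asset URL in Markdown
or as an attachment `url`.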

## Notifications & favorites

- **`notifications(filter, first)`** — Your inbox. Fields on `IssueNotification`: `type`, `readAt`, `snoozedUntilAt`, `issue`, `comment`, `actor`.
- **`notificationMarkReadAll(input)`** — Mark all read.
- **`notificationUpdate(id, input: {readAt, snoozedUntilAt})`** — Mark one read / snooze.
- **`notificationArchive(id)`** — Archive.
- **`favorites(first)`** — Your starred issues/projects/etc.
- **`favoriteCreate(input: {issueId | projectId | cycleId | labelId | documentId})`** — Star.
- **`favoriteDelete(id)`** — Unstar.

## Webhooks

- **`webhooks(first)` / `webhook(id)`** — List / get.
- **`webhookCreate(input: {url, teamId, allPublicTeams, resourceTypes, secret, enabled, label})`** — `resourceTypes` ∈ `Issue`, `Comment`, `Project`, `Cycle`, `IssueLabel`, `Reaction`, `ProjectUpdate`, `Document`, `Attachment`, `User`.
- **`webhookUpdate(id, input)` / `webhookDelete(id)`** — Manage.

Deliveries are `POST` with a JSON body
`{ action, type, actor, data, updatedFrom, url, createdAt, organizationId, webhookId, webhookTimestamp }`.
Verify the `Linear-Signature` header (hex HMAC-SHA256 of the raw body with `secret`).
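
A minimal verification sketch using the standard library. The name `verify_signature` is
hypothetical, and encoding the secret as UTF-8 is an assumption.

```python
import hashlib
import hmac


def verify_signature(raw_body: bytes, signature: str, secret: str) -> bool:
    """Hypothetical helper: check a Linear-Signature header value."""
    # Assumption: the secret is used as UTF-8 bytes.
    expected = hmac.new(secret.encode("utf-8"), raw_body, hashlib.sha256).hexdigest()
    # compare_digest is designed to resist timing attacks, unlike ==.
    return hmac.compare_digest(expected.encode("utf-8"), signature.encode("utf-8"))
```

Hash the bytes exactly as received: parsing and re-serializing the JSON can change whitespace or key
order and break the match.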

## Schema introspection

Discover any type's fields:

```graphql
{ __type(name: "Issue") { fields { name type { name kind ofType { name } } } } }
```
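
In GraphQL introspection, wrapper types (`NON_NULL`, `LIST`) have a null `name` and point at the
inner type through `ofType`. A small sketch for reading the result; `base_type_name` is a
hypothetical helper.

```python
def base_type_name(type_ref):
    """Hypothetical helper: follow ofType until a named type appears."""
    while type_ref is not None:
        if type_ref.get("name"):
            return type_ref["name"]
        # Wrapper type: descend one level.
        type_ref = type_ref.get("ofType")
    # The query did not nest ofType deeply enough to reach a named type.
    return None
```

The query above selects one level of `ofType`, so a doubly wrapped type such as `[String!]` comes
back as `None` until more `ofType { name ofType { name } }` levels are requested.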

List all root query and mutation fields:

```graphql
{ __schema { queryType { fields { name description } } mutationType { fields { name } } } }
```

---

## Cross-cutting notes

**IDs.** Use UUIDs in mutation inputs. `issue(id:)` and `team(id:)` accept human-readable
identifiers as a convenience, but `issueId` / `teamId` inputs do not, so fetch the UUID first.
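
One way to normalize either form before a mutation, as a sketch. `execute(query, variables)` is a
hypothetical callable returning the response's `data` object, `resolve_issue_id` is a hypothetical
helper, and the `String!` argument type is an assumption.

```python
import uuid

# Assumption: the id argument is typed as String.
LOOKUP = "query ($id: String!) { issue(id: $id) { id } }"


def resolve_issue_id(execute, ref):
    """Hypothetical helper: return a UUID for either a UUID or an identifier like ENG-123."""
    try:
        # Already a UUID: no request needed.
        return str(uuid.UUID(ref))
    except ValueError:
        # Not a UUID: let issue(id:) translate the human identifier.
        return execute(LOOKUP, {"id": ref})["issue"]["id"]
```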

**Markdown everywhere.** `Issue.description`, `Comment.body`, `Document.content`, and
`ProjectUpdate.body` are all Markdown. Linear also stores a ProseMirror `descriptionState`; write
Markdown and let Linear convert it.

**Soft deletes.** `*Delete` mutations move records to the trash (recoverable for 30 days);
`*Archive` mutations archive them (recoverable indefinitely). Pass `includeArchived: true` on
connections to see archived records.

**`lastSyncId`.** Mutations return a `lastSyncId` that you can use with Linear's sync APIs for
incremental replication. Ignore it for one-off calls.
